# Caching
Source: https://modelcontextprotocol.io/specification/2026-07-28/server/utilities/caching

The Model Context Protocol (MCP) lets servers attach caching hints to certain results, so clients can reuse responses instead of re-fetching them unnecessarily.
Caching complements [change notifications](#interaction-with-notifications), and both
mechanisms can be used together.

## Cacheable Results

Servers **MUST** include caching hints (`ttlMs` and `cacheScope`) on results with
`resultType: "complete"` returned by the following operations:

* `server/discover`
* `tools/list`
* `prompts/list`
* `resources/list`
* `resources/templates/list`
* `resources/read`

Interim results with `resultType: "input_required"` (see
[multi round-trip requests](/specification/2026-07-28/basic/patterns/mrtr)) are not cacheable
and carry no caching hints.
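
Both conditions (a listed method and a complete result) can be folded into one check. The
following is a minimal sketch, assuming results are decoded into plain dictionaries; the
helper name `carries_caching_hints` is hypothetical and not part of the protocol.

```python
# The operations whose complete results carry caching hints.
CACHEABLE_METHODS = frozenset({
    "server/discover",
    "tools/list",
    "prompts/list",
    "resources/list",
    "resources/templates/list",
    "resources/read",
})


def carries_caching_hints(method: str, result: dict) -> bool:
    """Hypothetical helper: True only for complete results of cacheable methods."""
    # Interim "input_required" results fail the second test and are never cached.
    # An absent resultType (earlier protocol versions) is treated as "complete".
    return method in CACHEABLE_METHODS and result.get("resultType", "complete") == "complete"
```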

## Cache Key

A cached response is identified by the request method together with the request
parameters that affect the result (for example, the `uri` for `resources/read`, or the
`cursor` for paginated list requests). Clients **MUST NOT** serve a cached response for
a request whose method or parameters differ from the request that produced it.

Results produced by retrying a request through the
[multi round-trip requests](/specification/2026-07-28/basic/patterns/mrtr) mechanism (that
is, requests carrying `inputResponses` or `requestState`) **MUST NOT** be cached,
as they depend on inputs that are not part of the cache key.
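
One way to derive such a key is to serialize the method and parameters canonically. This
sketch assumes that `inputResponses` and `requestState` appear at the top level of the
request parameters and, conservatively, that every parameter affects the result; the name
`cache_key` is hypothetical.

```python
import json
from typing import Optional


def cache_key(method: str, params: Optional[dict] = None) -> Optional[str]:
    """Hypothetical helper: return a cache key, or None if the result is uncacheable."""
    params = params or {}
    # Assumption: retry fields sit at the top level of the request params.
    if "inputResponses" in params or "requestState" in params:
        return None
    # Sorting keys makes the key independent of parameter order.
    # Assumption: every parameter is treated as affecting the result.
    return json.dumps([method, params], sort_keys=True, separators=(",", ":"))
```

Including too many parameters only costs extra cache misses, whereas omitting one that
affects the result could serve a response to a request that did not produce it.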

## Cacheable Model

Cacheable results carry two fields that provide caching hints to clients:

* The **Time-to-Live (TTL) Field**, `ttlMs`, is an integer specifying how long, in milliseconds, the client **MAY** consider the result fresh.
* The **Cache Scope Field**, `cacheScope`, indicates the intended scope of the cached response, either `"public"` or `"private"`.
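
On the server side, attaching the two fields might look like the sketch below. It assumes
both hints sit at the top level of the result object, next to the payload (as `ttlMs` does
in the sequence diagram on this page); `with_cache_hints` is a hypothetical helper and the
five-minute TTL is only illustrative.

```python
def with_cache_hints(result: dict, ttl_ms: int, cache_scope: str) -> dict:
    """Hypothetical helper: return a copy of `result` with both caching hints set."""
    # bool is a subclass of int in Python, so it is rejected explicitly.
    if isinstance(ttl_ms, bool) or not isinstance(ttl_ms, int) or ttl_ms < 0:
        raise ValueError("ttlMs must be a non-negative integer")
    if cache_scope not in ("public", "private"):
        raise ValueError('cacheScope must be "public" or "private"')
    # Assumption: hints are top-level fields of the result object.
    return {**result, "ttlMs": ttl_ms, "cacheScope": cache_scope}


# Illustrative tools/list result that may be reused for five minutes.
example = with_cache_hints({"resultType": "complete", "tools": []}, 300_000, "public")
```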

### Time-to-Live (TTL) Field

The `ttlMs` field is a hint from the server indicating how long, in
milliseconds, the client **MAY** consider the result fresh. Its semantics are
analogous to HTTP `Cache-Control: max-age`.

* If `ttlMs` is `0`, the client **SHOULD** consider the response immediately stale and
  **MAY** re-fetch every time the result is needed.
* If `ttlMs` is positive, the client **SHOULD** consider the result fresh for that many
  milliseconds after receiving the response.
* If `ttlMs` is absent, the client **SHOULD** assume a default of `0` (immediately stale)
  and rely on its own caching heuristics or on notifications. This should occur only with older server versions.
* If `ttlMs` is negative, the client **SHOULD** ignore the value and treat it as `0`.

Servers **MUST** provide a `ttlMs` value that is `>= 0`.
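
From the client's perspective, the four cases collapse into a single normalization step. A
minimal sketch, assuming the result is a dictionary; `effective_ttl_ms` is a hypothetical
name.

```python
def effective_ttl_ms(result: dict) -> int:
    """Hypothetical helper: the TTL a client applies to a received result."""
    ttl = result.get("ttlMs")
    if ttl is None:
        # Absent (older servers): default to immediately stale.
        return 0
    # Negative values are treated as 0; zero and positive values pass through.
    return max(ttl, 0)
```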

> [!NOTE]
>
> TTL is a **freshness hint**, not a guarantee. Servers **MAY** change the
> underlying data before the TTL expires. The TTL tells the client how long it
> can reasonably avoid re-fetching, not how long the data is guaranteed to
> remain unchanged.

#### Freshness Calculation

A client records the local time at which the response was received (`t_received`). The
response is considered **fresh** while:

```
now < t_received + ttlMs
```

Once the TTL expires, the response is **stale** and the client **SHOULD** re-fetch on
next access.
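
The inequality translates almost directly into code. This sketch assumes a monotonic clock
as the local time source, so that wall-clock adjustments do not stretch or shrink the TTL;
the `CachedResponse` and `now_ms` names are hypothetical.

```python
import time
from dataclasses import dataclass, field
from typing import Optional


def now_ms() -> int:
    """Local time in milliseconds (assumption: a monotonic clock is used)."""
    return time.monotonic_ns() // 1_000_000


@dataclass
class CachedResponse:
    """Hypothetical cache entry holding a result and its freshness data."""
    result: dict
    ttl_ms: int
    t_received: int = field(default_factory=now_ms)

    def is_fresh(self, now: Optional[int] = None) -> bool:
        now = now_ms() if now is None else now
        # Strict comparison: the entry is already stale at t_received + ttlMs.
        return now < self.t_received + self.ttl_ms
```

Because the comparison is strict, an entry with a TTL of `0` is never fresh, which matches
the "immediately stale" rule without a special case.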

Clients **SHOULD NOT** treat TTL as a polling interval that triggers automatic background
re-fetches. The TTL is a freshness hint: the client checks freshness when it needs the
data, and re-fetches only if stale. Implementations that do choose to poll **MUST**
apply jitter and backoff.
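
The specification does not prescribe a particular jitter or backoff scheme. For a client
that polls anyway, one possibility is capped exponential backoff with multiplicative
jitter, sketched below; the function name, the floor, the cap, and the 25% jitter range
are all illustrative assumptions.

```python
import random

MIN_DELAY_MS = 1_000      # Assumption: floor so that ttlMs = 0 cannot cause a tight loop.
MAX_DELAY_MS = 3_600_000  # Assumption: backoff stops growing at one hour.


def next_poll_delay_ms(ttl_ms: int, consecutive_failures: int) -> float:
    """Hypothetical helper: how long to wait before the next poll."""
    base = max(ttl_ms, MIN_DELAY_MS)
    # Double the delay per failure, capped, but never below the base interval.
    delay = min(base * 2 ** consecutive_failures, max(base, MAX_DELAY_MS))
    # Jitter spreads out clients whose entries expire at the same moment.
    return delay * random.uniform(1.0, 1.25)
```

Jitter only lengthens the delay here, so the client never polls before the TTL expires.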

Clients **MAY** re-fetch before the TTL expires if they have reason to believe the data
has changed (e.g., receiving an unexpected error on a tool call indicating the method was
not found or the parameters were invalid).

Clients **MAY** serve stale responses if errors occur during re-fetching (e.g., network
issues, server downtime).
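
These behaviors (check on access, re-fetch early on request, fall back to stale data on
failure) fit a read-through cache. The following is a sketch under the assumption that
transport failures surface as `OSError`; the `ReadThroughCache` class, its `force` flag,
and the `fetch` callback are hypothetical.

```python
import time


class ReadThroughCache:
    """Hypothetical cache that checks freshness only when data is requested."""

    def __init__(self, clock=lambda: time.monotonic() * 1000):
        self._clock = clock   # Returns the local time in milliseconds.
        self._entries = {}    # key -> (result, expiry time in milliseconds)

    def get(self, key, fetch, force=False):
        entry = self._entries.get(key)
        # `force` covers the case where the client suspects the data has changed.
        if entry is not None and not force and self._clock() < entry[1]:
            return entry[0]
        try:
            result = fetch()
        except OSError:
            # Assumption: network and availability errors are OSError subclasses.
            if entry is None:
                raise
            return entry[0]   # Fall back to the previously cached response.
        ttl = max(result.get("ttlMs", 0), 0)
        self._entries[key] = (result, self._clock() + ttl)
        return result
```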

### Cache Scope Field

The `cacheScope` field controls who may cache a response, analogous to HTTP
`Cache-Control: public` vs `Cache-Control: private`.

| Value | Meaning |
| - | - |
| `"public"` | The response does not contain user-specific data. Any client, shared gateway, or caching proxy **MAY** store and serve the cached response to any user. |
| `"private"` | The response contains private data that is not meant to be shared between callers. Cached responses **MAY** be reused within the same authorization context. Caches **MUST NOT** be shared across authorization contexts (e.g., a different access token requires a different cache). |
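
A shared gateway could honor both values by partitioning its cache. This sketch assumes
the access token identifies the authorization context and treats any scope other than
`"public"` (including a missing one) as private; `ScopedCache` is a hypothetical class,
and freshness checks are omitted for brevity.

```python
import hashlib
from typing import Optional


class ScopedCache:
    """Hypothetical cache with one shared partition and one partition per context."""

    def __init__(self):
        self._entries = {}  # (partition, key) -> result; partition None is shared

    @staticmethod
    def _context(access_token: str) -> str:
        # Assumption: the token identifies the context. Hashing avoids storing it.
        return hashlib.sha256(access_token.encode()).hexdigest()

    def put(self, key: str, result: dict, access_token: str) -> None:
        context = self._context(access_token)
        if result.get("cacheScope") == "public":
            # Drop this caller's older private copy so it cannot shadow the new entry.
            self._entries.pop((context, key), None)
            self._entries[(None, key)] = result
        else:
            # Assumption: anything not explicitly public is kept private.
            self._entries[(context, key)] = result

    def get(self, key: str, access_token: str) -> Optional[dict]:
        own = self._entries.get((self._context(access_token), key))
        return own if own is not None else self._entries.get((None, key))
```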

#### Choosing a Cache Scope

* **`"public"`** is appropriate for lists of tools, prompts, and resource templates when
  they are identical for all users.
* **`"private"`** is appropriate for `resources/read` results that depend on the
  authenticated user, or for filtered list results that vary per user.
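
As an illustration, a server that filters its tool list by role might choose the scope as
follows. The catalog layout, the role model, the tool names, and the TTL are hypothetical.

```python
def list_tools(catalog: list, caller_roles: set) -> dict:
    """Hypothetical tools/list handler; `catalog` holds (tool, required_role) pairs."""
    visible = [
        tool for tool, required in catalog
        if required is None or required in caller_roles
    ]
    # The scope depends on whether the list can vary, not on what this caller sees.
    varies_per_user = any(required is not None for _, required in catalog)
    return {
        "resultType": "complete",
        "tools": visible,
        "ttlMs": 300_000,  # Illustrative value.
        "cacheScope": "private" if varies_per_user else "public",
    }
```

A caller who happens to see every tool still receives `"private"`, since sharing that
response would expose restricted entries to callers who lack the role.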

## Interaction with Notifications

TTL and server-push notifications are complementary:

* A server **MAY** provide `ttlMs` without advertising `listChanged: true` in its
  capabilities. In this case, the client relies entirely on TTL-based freshness.
* A server **MAY** advertise `listChanged: true` **and** provide `ttlMs`. In this case,
  the client can use the TTL to avoid unnecessary re-fetches between notifications, and
  the notification acts as an immediate invalidation signal.

When a relevant notification arrives while a cached response is still fresh, it
**invalidates** that response, which should then be considered immediately stale.
For a cached `resources/read` result, the relevant notification is
[`notifications/resources/updated`](/specification/2026-07-28/server/resources#subscriptions) for that
resource or a sub-resource of it.

```mermaid
sequenceDiagram
    participant Client
    participant Server

    Client->>Server: tools/list
    Server-->>Client: { tools: [...], ttlMs: 300000 }
    Note over Client: Cache response, fresh for 5 min

    Note over Client: 2 minutes later...
    Client->>Client: Need tools list → cache still fresh, use cached

    Note over Client: 3 minutes later (TTL expired)...
    Client->>Client: Need tools list → cache stale
    Client->>Server: tools/list
    Server-->>Client: { tools: [...], ttlMs: 300000 }

    Note over Server: Tools change before TTL expires
    Server-->>Client: notifications/tools/list_changed
    Note over Client: Invalidate cache immediately
    Client->>Server: tools/list
    Server-->>Client: { tools: [...], ttlMs: 300000 }
```
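
The invalidation step can be sketched as a lookup from notification to affected entries.
The sketch keys entries by `(method, uri or cursor)` and takes the sub-resource test as a
function supplied by the caller; the helper names are not defined by this page.

```python
# The cached list method each list_changed notification affects.
LIST_CHANGED = {
    "notifications/tools/list_changed": {"tools/list"},
    "notifications/prompts/list_changed": {"prompts/list"},
    "notifications/resources/list_changed": {"resources/list"},
}


def covers(cached_uri: str, updated_uri: str, is_sub_resource) -> bool:
    """True if the update is for the cached resource or a sub-resource of it."""
    return updated_uri == cached_uri or is_sub_resource(updated_uri, cached_uri)


def invalidate(cache: dict, notification: dict, is_sub_resource) -> None:
    """Hypothetical handler: drop every entry the notification makes stale."""
    method = notification["method"]
    if method == "notifications/resources/updated":
        uri = notification["params"]["uri"]
        stale = [
            k for k in cache
            if k[0] == "resources/read" and covers(k[1], uri, is_sub_resource)
        ]
    else:
        # All cached pages of an affected list are dropped, whatever their cursor.
        stale = [k for k in cache if k[0] in LIST_CHANGED.get(method, set())]
    for key in stale:
        del cache[key]
```

A client that wants to serve stale data when a re-fetch fails could mark these entries as
expired instead of deleting them.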

## Interaction with Pagination

When a list result is [paginated](/specification/2026-07-28/server/utilities/pagination), each
page is an independently cacheable response, consistent with how HTTP
`Cache-Control` treats paginated resources.

* Each page response carries its own `ttlMs` value. The freshness clock for each page
  starts at the time that page was received.
* Servers **MAY** return different `ttlMs` values on different pages (e.g., a longer TTL
  for early pages of a stable list, a shorter TTL for the final page).
* When a cached page expires, the client **SHOULD** re-fetch that page using its cursor.
* There is no cross-page consistency guarantee. If the underlying data changes between
  page fetches, clients may observe duplicates or gaps.
* Clients that require a consistent snapshot of the full list **SHOULD** re-fetch from
  the beginning (without a cursor).
* If a cursor becomes invalid (e.g., the server returns an error for a previously valid
  cursor), the client **SHOULD** discard all cached pages and re-fetch from the
  beginning.
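
The per-page rules above might be combined as in this sketch of a `tools/list` walk. It
assumes each page reports the following cursor in `nextCursor`, and that the hypothetical
`fetch_page` callback raises the hypothetical `InvalidCursor` error when the server
rejects a cursor.

```python
class InvalidCursor(Exception):
    """Hypothetical error raised when the server rejects a cursor."""


def _walk(fetch_page, pages: dict, now_ms) -> list:
    tools, cursor = [], None  # A cursor of None requests the first page.
    while True:
        entry = pages.get(cursor)
        if entry is None or now_ms() >= entry[1]:
            page = fetch_page(cursor)
            # Each page has its own TTL, counted from when that page arrived.
            entry = (page, now_ms() + max(page.get("ttlMs", 0), 0))
            pages[cursor] = entry
        tools.extend(entry[0]["tools"])
        cursor = entry[0].get("nextCursor")  # Assumption: absent on the last page.
        if cursor is None:
            return tools


def list_all_tools(fetch_page, pages: dict, now_ms) -> list:
    """Collect all tools; `pages` maps cursor -> (page, expiry in milliseconds)."""
    try:
        return _walk(fetch_page, pages, now_ms)
    except InvalidCursor:
        # Discard every cached page and start again without a cursor.
        pages.clear()
        return _walk(fetch_page, pages, now_ms)
```

Because fresh and newly fetched pages are mixed, the combined list may contain duplicates
or gaps. Clearing `pages` before the call forces a re-fetch from the beginning.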

Servers **MUST** apply the same `cacheScope` to all response pages for a given list
request. For example, if the first page of a `tools/list` response has
`cacheScope: "private"`, all subsequent pages for that request **MUST** also be
`"private"`.
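
A server's test suite could verify this rule with a small check over the pages of one list
request. The sketch below is only illustrative, and `uniform_cache_scope` is a
hypothetical name.

```python
def uniform_cache_scope(pages: list) -> str:
    """Hypothetical check: return the single scope shared by all pages."""
    scopes = {page["cacheScope"] for page in pages}
    # ttlMs may differ between pages, but cacheScope may not.
    if len(scopes) != 1:
        raise ValueError(f"expected one cacheScope, found {sorted(scopes)}")
    return scopes.pop()
```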

## Security Considerations

A `cacheScope` of `"public"` indicates that the response does not contain user-specific data and can be safely shared. Servers **MUST** be aware that such responses may be shared between callers even if the result comes from an authenticated endpoint. For example, the result of an authenticated `tools/list` call with a `"public"` `cacheScope` may be cached by a client and shared outside the initial request's authorization context (i.e., requests made with different access tokens can be served from the same cache).

Server implementors:

* should ensure that `cacheScope` correctly reflects the intended visibility of each primitive.
* **MUST** apply appropriate per-primitive access controls, and **MUST NOT** rely on
  `cacheScope` alone to prevent unauthorized access to primitives.
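
To illustrate the separation, the following sketch of a `resources/read` handler checks
authorization on every request and sets `cacheScope` only as a hint. The access list, the
URI, the caller names, and the use of `PermissionError` are hypothetical.

```python
# Hypothetical data: resource contents and the callers allowed to read them.
RESOURCES = {"file:///reports/summary.txt": "example contents"}
ALLOWED_READERS = {"file:///reports/summary.txt": {"alice"}}


def read_resource(uri: str, caller: str) -> dict:
    """Hypothetical resources/read handler with per-resource access control."""
    # Enforcement happens here, even if the caller learned the URI from a cached list.
    if caller not in ALLOWED_READERS.get(uri, set()):
        raise PermissionError(f"{caller} may not read {uri}")
    return {
        "resultType": "complete",
        "contents": [{"uri": uri, "text": RESOURCES[uri]}],
        "ttlMs": 60_000,          # Illustrative value.
        "cacheScope": "private",  # Instructs caches; it does not authorize anyone.
    }
```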