# Completion
Source: https://modelcontextprotocol.io/specification/2026-07-28/server/utilities/completion

The Model Context Protocol (MCP) provides a standardized way for servers to offer
autocompletion suggestions for the arguments of prompts and resource templates. As
users fill in argument values for a specific prompt (identified by name) or resource
template (identified by URI), servers can suggest values that fit the current context.

> [!NOTE]
>
> For brevity, the request examples on this page omit the `_meta` request
> metadata (`io.modelcontextprotocol/protocolVersion`,
> `io.modelcontextprotocol/clientInfo`, and
> `io.modelcontextprotocol/clientCapabilities`). Every request **MUST** include
> the required `_meta` fields; see
> [`_meta`](/specification/2026-07-28/basic/index#_meta).

## User Interaction Model

Completion in MCP is designed to support interactive user experiences similar to IDE code
completion.

For example, applications may show completion suggestions in a dropdown or popup menu as
users type, with the ability to filter and select from available options.

However, implementations are free to expose completion through any interface pattern that
suits their needs; the protocol itself does not mandate any specific user interaction
model.

## Capabilities

Servers that support completions **MUST** declare the `completions` capability:

```json
{
  "capabilities": {
    "completions": {}
  }
}
```
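A client can check for this declaration before sending any completion request. The
following is a minimal sketch, assuming the server's `capabilities` object has already
been parsed into a dictionary; `supports_completions` is a hypothetical helper name.

```python
from typing import Any


def supports_completions(capabilities: dict[str, Any]) -> bool:
    """Hypothetical helper: report whether `completions` was declared."""
    # Test for the key itself: the declared value is an empty object, which is
    # falsy in Python, so a truthiness check would wrongly report "unsupported".
    return "completions" in capabilities
```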

## Protocol Messages

### Requesting Completions

To get completion suggestions, clients send a `completion/complete` request. The `ref`
field identifies the prompt or resource template being completed, and `argument` carries
the argument name and its current value:

**Request:**

```json
{
  "jsonrpc": "2.0",
  "id": 1,
  "method": "completion/complete",
  "params": {
    "ref": {
      "type": "ref/prompt",
      "name": "code_review"
    },
    "argument": {
      "name": "language",
      "value": "py"
    }
  }
}
```

**Response:**

```json
{
  "jsonrpc": "2.0",
  "id": 1,
  "result": {
    "resultType": "complete",
    "completion": {
      "values": ["python", "pytorch", "pyside"],
      "total": 10,
      "hasMore": true
    }
  }
}
```
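One way a client might assemble such a request is sketched here. The function name and
the counter-based IDs are illustrative assumptions, and the sketch assumes the caller
supplies the required `_meta` fields, which it places under `params`.

```python
import itertools
from typing import Any

# Assumption: a simple counter is enough to give each request a fresh ID.
_request_ids = itertools.count(1)


def prompt_completion_request(
    prompt: str, argument: str, value: str, meta: dict[str, Any]
) -> dict[str, Any]:
    """Hypothetical helper: build a completion/complete request for a prompt."""
    return {
        "jsonrpc": "2.0",
        "id": next(_request_ids),
        "method": "completion/complete",
        "params": {
            "_meta": meta,  # required metadata, omitted from the JSON examples
            "ref": {"type": "ref/prompt", "name": prompt},
            "argument": {"name": argument, "value": value},
        },
    }
```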

For prompts or URI templates with multiple arguments, clients should include the values
of already-resolved arguments in the `context.arguments` object, so that the server can
take them into account when completing the remaining arguments.

**Request:**

```json
{
  "jsonrpc": "2.0",
  "id": 1,
  "method": "completion/complete",
  "params": {
    "ref": {
      "type": "ref/prompt",
      "name": "code_review"
    },
    "argument": {
      "name": "framework",
      "value": "fla"
    },
    "context": {
      "arguments": {
        "language": "python"
      }
    }
  }
}
```

**Response:**

```json
{
  "jsonrpc": "2.0",
  "id": 1,
  "result": {
    "resultType": "complete",
    "completion": {
      "values": ["flask"],
      "total": 1,
      "hasMore": false
    }
  }
}
```
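On the server side, `context.arguments` can narrow the candidate pool. This is a minimal
sketch for the `framework` argument, assuming a hypothetical in-memory `FRAMEWORKS` table
and simple prefix matching; neither is prescribed by the protocol.

```python
from typing import Any

# Hypothetical sample data, keyed by the already-resolved `language` argument.
FRAMEWORKS = {
    "python": ["django", "fastapi", "flask"],
    "dart": ["flutter"],
}


def complete_framework(params: dict[str, Any]) -> list[str]:
    """Hypothetical helper: suggest frameworks, using context when present."""
    prefix = params["argument"]["value"].lower()
    # Both `context` and `context.arguments` are optional.
    resolved = params.get("context", {}).get("arguments", {})
    language = resolved.get("language")
    if language in FRAMEWORKS:
        pool = FRAMEWORKS[language]
    else:
        # Without a known language, fall back to every framework.
        pool = [name for names in FRAMEWORKS.values() for name in names]
    return [name for name in pool if name.startswith(prefix)]
```

With this sample data, the value `fl` matches both `flask` and `flutter` when no context
is sent, but only `flask` once `language` is resolved to `python`.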

### Reference Types

The protocol supports two types of completion references:

| Type | Description | Example |
| - | - | - |
| `ref/prompt` | References a prompt by name | `{"type": "ref/prompt", "name": "code_review"}` |
| `ref/resource` | References a resource URI or URI template | `{"type": "ref/resource", "uri": "file:///{path}"}` |
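Because the identifying field differs by type (`name` for prompts, `uri` for resources), a
server typically branches on `type` first. A minimal sketch, assuming a hypothetical
`CANDIDATES` lookup table with sample values:

```python
from typing import Any

# Hypothetical sample data, keyed by (type, identifier, argument name).
CANDIDATES = {
    ("ref/prompt", "code_review", "language"): ["python", "rust"],
    ("ref/resource", "file:///{path}", "path"): ["README.md", "src/main.py"],
}


def candidates_for(ref: dict[str, Any], argument_name: str) -> list[str]:
    """Hypothetical helper: look up the candidate values for a reference."""
    if ref["type"] == "ref/prompt":
        identifier = ref["name"]
    elif ref["type"] == "ref/resource":
        identifier = ref["uri"]
    else:
        raise ValueError(f"unknown reference type: {ref['type']}")
    return CANDIDATES.get((ref["type"], identifier, argument_name), [])
```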

### Completion Results

Servers return an array of completion values ranked by relevance, with:

* At most 100 items per response
* An optional total number of available matches
* An optional boolean indicating whether additional results exist
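These constraints can be sketched as a small result builder. The ranking scheme (prefix
matches first, then fuzzy matches from `difflib` with a `0.6` cutoff) is an assumption for
illustration; the protocol does not define how relevance is computed.

```python
import difflib
from typing import Any

MAX_VALUES = 100  # protocol limit per response


def completion_result(query: str, candidates: list[str]) -> dict[str, Any]:
    """Hypothetical helper: rank candidates and cap the response size."""
    prefix = [c for c in candidates if c.startswith(query)]
    rest = [c for c in candidates if not c.startswith(query)]
    # Assumed fuzzy fallback; get_close_matches requires n > 0.
    fuzzy = difflib.get_close_matches(query, rest, n=max(1, len(rest)), cutoff=0.6)
    ranked = prefix + fuzzy
    values = ranked[:MAX_VALUES]
    return {
        "resultType": "complete",
        "completion": {
            "values": values,
            "total": len(ranked),  # counts all matches, not only those returned
            "hasMore": len(ranked) > len(values),
        },
    }
```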

## Message Flow

```mermaid
sequenceDiagram
    participant Client
    participant Server

    Note over Client: User types argument
    Client->>Server: completion/complete
    Server-->>Client: Completion suggestions

    Note over Client: User continues typing
    Client->>Server: completion/complete
    Server-->>Client: Refined suggestions
```
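If the user keeps typing before a response arrives, several requests may be in flight at
once. Assuming responses can arrive out of order, a client might keep only the response to
its most recent request. `SuggestionView` and its methods are hypothetical names.

```python
from typing import Any, Optional


class SuggestionView:
    """Hypothetical UI state that ignores responses to superseded requests."""

    def __init__(self) -> None:
        self._latest_id: Optional[int] = None
        self.values: list[str] = []

    def on_request_sent(self, request_id: int) -> None:
        # Each new request makes all earlier ones stale.
        self._latest_id = request_id

    def on_response(self, response: dict[str, Any]) -> bool:
        """Apply the response and return True only if it is a current result."""
        if response.get("id") != self._latest_id or "result" not in response:
            return False
        self.values = response["result"]["completion"]["values"]
        return True
```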

## Data Types

### CompleteRequest

* `ref`: A `PromptReference` or `ResourceTemplateReference`. For
  `ResourceTemplateReference`, `uri` is a URI or URI template.
* `argument`: Object containing:
  * `name`: Argument name
  * `value`: Current value
* `context`: Optional object containing:
  * `arguments`: Optional mapping of already-resolved argument names to their values.

### CompleteResult

* `completion`: Object containing:
  * `values`: Array of suggestions (max 100)
  * `total`: Optional total number of matches
  * `hasMore`: Optional flag indicating whether additional results exist
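The field lists above can be expressed as type definitions to make the required and
optional fields explicit. This sketch covers only the fields listed on this page; the
class names other than `PromptReference` and `ResourceTemplateReference` are hypothetical,
and the string and integer types are inferred from the JSON examples.

```python
from typing import Literal, TypedDict, Union


class PromptReference(TypedDict):
    type: Literal["ref/prompt"]
    name: str


class ResourceTemplateReference(TypedDict):
    type: Literal["ref/resource"]
    uri: str  # a URI or URI template


class Argument(TypedDict):  # hypothetical name
    name: str
    value: str


class Context(TypedDict, total=False):  # hypothetical name
    arguments: dict[str, str]


class _RequiredParams(TypedDict):
    ref: Union[PromptReference, ResourceTemplateReference]
    argument: Argument


class CompleteParams(_RequiredParams, total=False):  # hypothetical name
    context: Context  # optional


class _RequiredCompletion(TypedDict):
    values: list[str]  # at most 100 entries; not enforced by the type


class Completion(_RequiredCompletion, total=False):  # hypothetical name
    total: int  # optional
    hasMore: bool  # optional
```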

## Error Handling

Servers **SHOULD** return standard JSON-RPC errors for common failure cases:

* Capability not supported: `-32601` (Method not found)
* Invalid prompt name: `-32602` (Invalid params)
* Missing required arguments: `-32602` (Invalid params)
* Internal errors: `-32603` (Internal error)
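The mapping above might look like the following in a request handler. This is a minimal
sketch that handles prompt references only; `handle_complete`, the `providers` registry,
and the error message strings are assumptions.

```python
from typing import Any, Callable

# Hypothetical: maps a prompt name to a function of (argument name, value).
Providers = dict[str, Callable[[str, str], list[str]]]


def _error(request_id: Any, code: int, message: str) -> dict[str, Any]:
    return {
        "jsonrpc": "2.0",
        "id": request_id,
        "error": {"code": code, "message": message},
    }


def handle_complete(
    request: dict[str, Any], providers: Providers, supported: bool = True
) -> dict[str, Any]:
    """Hypothetical handler for completion/complete on prompt references."""
    request_id = request.get("id")
    if not supported:
        return _error(request_id, -32601, "Method not found")
    try:
        prompt = request["params"]["ref"]["name"]
        name = request["params"]["argument"]["name"]
        value = request["params"]["argument"]["value"]
    except (KeyError, TypeError):
        return _error(request_id, -32602, "Missing required arguments")
    if not isinstance(prompt, str) or prompt not in providers:
        return _error(request_id, -32602, "Invalid prompt name")
    try:
        values = providers[prompt](name, value)
    except Exception:
        # Keep the message generic so internal details are not exposed.
        return _error(request_id, -32603, "Internal error")
    result = {"resultType": "complete", "completion": {"values": values[:100]}}
    return {"jsonrpc": "2.0", "id": request_id, "result": result}
```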

## Implementation Considerations

1. Servers **SHOULD**:
   * Return suggestions sorted by relevance
   * Implement fuzzy matching where appropriate
   * Rate limit completion requests
   * Validate all inputs

2. Clients **SHOULD**:
   * Debounce rapid completion requests
   * Cache completion results where appropriate
   * Handle missing or partial results gracefully
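The client recommendations can be combined in a small wrapper. This is a minimal sketch,
assuming a caller-supplied async `send` function that transmits the request params and
returns the result object; `DebouncedCompleter` and the 0.2 second delay are hypothetical.

```python
import asyncio
import json
from typing import Any, Awaitable, Callable, Optional


class DebouncedCompleter:
    """Hypothetical client wrapper: debounce, cache, tolerate partial results."""

    def __init__(
        self,
        send: Callable[[dict[str, Any]], Awaitable[dict[str, Any]]],
        delay: float = 0.2,  # assumed quiet period in seconds
    ) -> None:
        self._send = send
        self._delay = delay
        self._cache: dict[str, list[str]] = {}
        self._generation = 0

    async def complete(self, params: dict[str, Any]) -> Optional[list[str]]:
        """Return suggestions, or None if a newer call superseded this one."""
        self._generation += 1
        generation = self._generation
        # Key on the full params so different contexts are cached separately.
        key = json.dumps(params, sort_keys=True)
        if key in self._cache:
            return self._cache[key]
        await asyncio.sleep(self._delay)
        if generation != self._generation:
            return None  # the user kept typing; skip this request
        result = await self._send(params)
        # Treat missing fields as an empty suggestion list.
        values = result.get("completion", {}).get("values", [])
        self._cache[key] = values
        return values
```

The cache here never expires, so a real client would likely bound its size or clear it
when the underlying data may have changed.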

## Security

Implementations **MUST**:

* Validate all completion inputs
* Implement appropriate rate limiting
* Control access to sensitive suggestions
* Prevent completion-based information disclosure
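One possible way to address these requirements is sketched here. The sliding-window rate
limiter, the role-based access model, the 256-character input limit, and all names are
assumptions for illustration rather than part of the protocol.

```python
import time
from collections import defaultdict, deque
from typing import Any, Callable

MAX_INPUT_LENGTH = 256  # assumed limit


class RateLimiter:
    """Hypothetical sliding-window limiter: `limit` calls per `window` seconds."""

    def __init__(
        self, limit: int, window: float, clock: Callable[[], float] = time.monotonic
    ) -> None:
        self._limit = limit
        self._window = window
        self._clock = clock
        self._hits: defaultdict[str, deque[float]] = defaultdict(deque)

    def allow(self, caller: str) -> bool:
        now = self._clock()
        hits = self._hits[caller]
        # Drop timestamps that have left the window.
        while hits and now - hits[0] >= self._window:
            hits.popleft()
        if len(hits) >= self._limit:
            return False
        hits.append(now)
        return True


def authorized_completion(
    prefix: Any, entries: list[tuple[str, str]], roles: set[str]
) -> dict[str, Any]:
    """Hypothetical helper; `entries` holds (value, required role) pairs."""
    if not isinstance(prefix, str) or len(prefix) > MAX_INPUT_LENGTH:
        raise ValueError("invalid completion input")
    # Filter by access before counting, so hidden values affect no field.
    visible = [v for v, role in entries if role in roles and v.startswith(prefix)]
    return {
        "values": visible[:100],
        "total": len(visible),
        "hasMore": len(visible) > 100,
    }
```

Computing `total` and `hasMore` after the access check matters: if they counted
restricted entries, a caller could infer that those entries exist by probing prefixes.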