# Logging
Source: https://modelcontextprotocol.io/specification/2026-07-28/server/utilities/logging

> [!WARNING]
>
> **Deprecated**: The Logging feature is deprecated as of protocol version
> `2026-07-28`
> ([SEP-2577](https://github.com/modelcontextprotocol/modelcontextprotocol/pull/2577)).
> Under the [feature lifecycle policy](/community/feature-lifecycle), it remains
> in the specification for at least twelve months after this revision's release
> before it becomes eligible for removal. New implementations **SHOULD NOT**
> adopt it; existing implementations **SHOULD** migrate to logging to `stderr`
> for stdio transports, or to [OpenTelemetry](https://opentelemetry.io/) for
> structured observability. See the [deprecated features
> registry](/specification/2026-07-28/deprecated).
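
For a stdio server, the `stderr` migration can be small. The following is a minimal
sketch using Python's standard `logging` module, assuming that `stdout` is reserved for
JSON-RPC traffic. The helper name `make_stderr_logger`, the default level, and the format
string are illustrative assumptions, not part of the specification.

```python
import logging
import sys


def make_stderr_logger(name: str) -> logging.Logger:
    """Hypothetical helper: return a logger that writes only to stderr."""
    logger = logging.getLogger(name)
    logger.setLevel(logging.INFO)  # Assumed default level
    # Do not pass records to root handlers, which might write to stdout.
    logger.propagate = False
    if not logger.handlers:  # Avoid duplicate handlers on repeated calls
        handler = logging.StreamHandler(sys.stderr)
        # Assumed format; any layout works because clients do not parse it as JSON-RPC.
        handler.setFormatter(logging.Formatter("%(levelname)s %(name)s %(message)s"))
        logger.addHandler(handler)
    return logger


log = make_stderr_logger("database")
log.error("Connection failed")
```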

The Model Context Protocol (MCP) provides a standardized way for servers to send
structured log messages to clients. Clients control logging verbosity per request via
`_meta`. Servers send notifications that carry a severity level, an optional logger
name, and arbitrary JSON-serializable data.

## User Interaction Model

Implementations are free to expose logging through any interface pattern that suits their
needs; the protocol does not mandate a specific user interaction model.

## Capabilities

Servers that emit log message notifications **MUST** declare the `logging` capability:

```json
{
  "capabilities": {
    "logging": {}
  }
}
```
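
A client might check for this declaration before asking for log messages. The sketch
below assumes the declaration has already been parsed into a dictionary shaped like the
JSON above; `declares_logging` is a hypothetical helper name.

```python
import json


def declares_logging(declaration: dict) -> bool:
    """Hypothetical helper: report whether the `logging` capability is declared."""
    capabilities = declaration.get("capabilities", {})
    # The value is an empty object, which is falsy in Python, so test for the key.
    return "logging" in capabilities


declared = json.loads('{"capabilities": {"logging": {}}}')
print(declares_logging(declared))  # True
```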

## Log Levels

The protocol follows the standard syslog severity levels specified in
[RFC 5424](https://datatracker.ietf.org/doc/html/rfc5424#section-6.2.1), listed here from
least to most severe:

| Level | Description | Example Use Case |
| - | - | - |
| debug | Detailed debugging information | Function entry/exit points |
| info | General informational messages | Operation progress updates |
| notice | Normal but significant events | Configuration changes |
| warning | Warning conditions | Deprecated feature usage |
| error | Error conditions | Operation failures |
| critical | Critical conditions | System component failures |
| alert | Action must be taken immediately | Data corruption detected |
| emergency | System is unusable | Complete system failure |
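
Levels travel as strings, so comparing two of them requires an explicit ordering. One
way to encode it is sketched below; the names `at_or_above` and `syslog_severity` are
hypothetical helpers rather than protocol or SDK functions.

```python
# Levels ordered from least to most severe, as in the table.
LEVELS = ("debug", "info", "notice", "warning",
          "error", "critical", "alert", "emergency")
RANK = {name: index for index, name in enumerate(LEVELS)}


def at_or_above(level: str, minimum: str) -> bool:
    """Hypothetical helper: True if `level` is at least as severe as `minimum`."""
    return RANK[level] >= RANK[minimum]


def syslog_severity(level: str) -> int:
    """Hypothetical helper: RFC 5424 code, from 0 (emergency) to 7 (debug)."""
    return 7 - RANK[level]


print(at_or_above("error", "warning"))  # True
print(syslog_severity("error"))  # 3
```

RFC 5424 assigns lower numbers to more severe levels, so code that compares the numeric
codes directly has to reverse the comparison.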

## Requesting Log Messages

### Per-request log level

To receive log messages for a specific request, include
`io.modelcontextprotocol/logLevel` in the request's `_meta`. The server **MUST NOT**
emit `notifications/message` for a request that does not include this field.
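
As a minimal sketch, a client could attach the field to an outgoing request as follows.
It assumes `_meta` sits inside `params` and omits any other `_meta` fields a real request
may need. The helper `with_log_level`, the `tools/call` request, and the tool name
`query_orders` are illustrative assumptions.

```python
import json

LOG_LEVEL_KEY = "io.modelcontextprotocol/logLevel"


def with_log_level(request: dict, level: str) -> dict:
    """Hypothetical helper: return a copy of `request` that opts in to logging."""
    params = dict(request.get("params", {}))
    # Merge instead of overwriting so existing `_meta` entries survive.
    params["_meta"] = {**params.get("_meta", {}), LOG_LEVEL_KEY: level}
    return {**request, "params": params}


request = {
    "jsonrpc": "2.0",
    "id": 1,
    "method": "tools/call",
    "params": {"name": "query_orders", "arguments": {}},  # Hypothetical tool
}
verbose = with_log_level(request, "warning")
print(json.dumps(verbose, indent=2))
```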

When the field is present, the server **MAY** send `notifications/message`
notifications at or above the requested level on the response stream of that
request, before the final response. `notifications/message` is request-scoped:
the server **MUST NOT** deliver it on a
[`subscriptions/listen`](/specification/2026-07-28/basic/patterns/subscriptions)
stream or on any stream other than the one carrying the response to the request
that set the log level.
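
These rules can be sketched by modeling a request's response stream as a generator. The
example assumes the requested level has already been validated and that log records are
`(level, data)` pairs; `response_stream` and the sample values are hypothetical.

```python
from typing import Any, Iterable, Iterator

LOG_LEVEL_KEY = "io.modelcontextprotocol/logLevel"
LEVELS = ("debug", "info", "notice", "warning",
          "error", "critical", "alert", "emergency")


def response_stream(request: dict, records: Iterable[tuple[str, Any]],
                    result: dict) -> Iterator[dict]:
    """Hypothetical helper: yield every message sent on this request's stream."""
    minimum = request.get("params", {}).get("_meta", {}).get(LOG_LEVEL_KEY)
    if minimum is not None:  # Without the field, no log messages are emitted
        for level, data in records:
            if LEVELS.index(level) >= LEVELS.index(minimum):
                yield {
                    "jsonrpc": "2.0",
                    "method": "notifications/message",
                    "params": {"level": level, "data": data},
                }
    # The final response comes after all log notifications.
    yield {"jsonrpc": "2.0", "id": request["id"], "result": result}


records = [("debug", "entering handler"), ("error", "retry failed")]  # Sample data
opted_in = {"id": 1, "params": {"_meta": {LOG_LEVEL_KEY: "warning"}}}
messages = list(response_stream(opted_in, records, {}))
print(len(messages))  # 2
```

Reading the level from the request itself, rather than from shared server state, makes it
harder for one request's log messages to end up on another stream.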

## Protocol Messages

### Log Message Notifications

Servers send log messages using `notifications/message` notifications:

```json
{
  "jsonrpc": "2.0",
  "method": "notifications/message",
  "params": {
    "level": "error",
    "logger": "database",
    "data": {
      "error": "Connection failed",
      "details": {
        "host": "localhost",
        "port": 5432
      }
    }
  }
}
```
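
A server might build this message with a small helper that omits `logger` when no name is
given and fails early on data that cannot be serialized. This is a sketch only;
`log_notification` is a hypothetical name, not an SDK function.

```python
import json
from typing import Any, Optional


def log_notification(level: str, data: Any, logger: Optional[str] = None) -> str:
    """Hypothetical helper: serialize a `notifications/message` notification."""
    params = {"level": level, "data": data}
    if logger is not None:  # The logger name is optional
        params["logger"] = logger
    # JSON-RPC notifications carry no `id`. json.dumps raises TypeError for
    # unsupported types and, with allow_nan=False, ValueError for NaN or infinity.
    return json.dumps(
        {"jsonrpc": "2.0", "method": "notifications/message", "params": params},
        allow_nan=False,
    )


wire = log_notification("error", {"error": "Connection failed"}, logger="database")
print(wire)
```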

## Error Handling

If the `io.modelcontextprotocol/logLevel` value carried in a request's `_meta`
is not a recognized [log level](#log-levels), the server **SHOULD** reject that
request with a standard JSON-RPC error. The relevant error codes are:

* Invalid log level: `-32602` (Invalid params)
* Internal errors: `-32603` (Internal error)
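
The invalid-level case could be checked before the request is handled, as in this minimal
sketch. The helper `check_log_level` and the wording of the error message are
assumptions; only the `-32602` code comes from the list above.

```python
from typing import Optional

LOG_LEVEL_KEY = "io.modelcontextprotocol/logLevel"
LEVELS = ("debug", "info", "notice", "warning",
          "error", "critical", "alert", "emergency")


def check_log_level(request: dict) -> Optional[dict]:
    """Hypothetical helper: return an error response, or None if the request is fine."""
    meta = request.get("params", {}).get("_meta", {})
    # An absent field is valid: it means the client wants no log messages.
    if LOG_LEVEL_KEY not in meta or meta[LOG_LEVEL_KEY] in LEVELS:
        return None
    return {
        "jsonrpc": "2.0",
        "id": request["id"],
        # The message text is an assumption; -32602 is "Invalid params".
        "error": {"code": -32602, "message": "Invalid log level"},
    }


bad = {"id": 7, "params": {"_meta": {LOG_LEVEL_KEY: "verbose"}}}
rejection = check_log_level(bad)
print(rejection["error"]["code"])  # -32602
```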

## Implementation Considerations

1. Servers **SHOULD**:
   * Rate-limit log messages
   * Include relevant context in the `data` field
   * Use consistent logger names
   * Remove sensitive information

2. Clients **MAY**:
   * Present log messages in the UI
   * Implement log filtering and search
   * Indicate severity visually
   * Persist log messages
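
The specification does not prescribe a rate-limiting algorithm. A token bucket is one
common choice, sketched below; the `TokenBucket` class and the rate and capacity values
are illustrative assumptions.

```python
import time
from typing import Callable


class TokenBucket:
    """Hypothetical limiter: allows bursts of `capacity`, refills at `rate` per second."""

    def __init__(self, rate: float, capacity: float,
                 clock: Callable[[], float] = time.monotonic) -> None:
        self.rate = rate
        self.capacity = capacity
        self.clock = clock
        self.tokens = capacity  # Start full so an initial burst is allowed
        self.updated = clock()

    def allow(self) -> bool:
        """Spend one token and return True, or return False if none is available."""
        now = self.clock()
        # Refill in proportion to elapsed time, never beyond capacity.
        self.tokens = min(self.capacity, self.tokens + (now - self.updated) * self.rate)
        self.updated = now
        if self.tokens >= 1:
            self.tokens -= 1
            return True
        return False


# A frozen clock shows the burst limit; rate and capacity are assumed values.
bucket = TokenBucket(rate=10, capacity=3, clock=lambda: 0.0)
decisions = [bucket.allow() for _ in range(5)]
print(decisions)  # [True, True, True, False, False]
```

A server would call `allow()` before each `notifications/message` and drop or summarize
the message when it returns `False`.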

## Security

1. Log messages **MUST NOT** contain:
   * Credentials or secrets
   * Personally identifiable information
   * Internal system details that could aid attacks

2. Implementations **SHOULD**:
   * Rate-limit messages
   * Validate all data fields
   * Control access to logs
   * Monitor for sensitive content
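
One partial safeguard is to mask values by key name before a log message is sent. The
sketch below assumes `data` holds only JSON-style dictionaries, lists, and scalars; the
`redact` helper and the list of sensitive key names are illustrative assumptions.

```python
from typing import Any

# Assumed deny list; real deployments need their own.
SENSITIVE_KEYS = {"password", "token", "secret", "api_key", "email"}


def redact(data: Any) -> Any:
    """Hypothetical helper: return a copy of `data` with sensitive values masked."""
    if isinstance(data, dict):
        return {
            key: "[REDACTED]" if str(key).lower() in SENSITIVE_KEYS else redact(value)
            for key, value in data.items()
        }
    if isinstance(data, list):
        return [redact(item) for item in data]
    return data  # Scalars pass through unchanged


cleaned = redact({"error": "Connection failed", "details": {"Password": "example"}})
print(cleaned["details"]["Password"])  # [REDACTED]
```

Key-based masking does not catch secrets embedded in free-form strings, such as a
connection URL inside an error message, so it complements monitoring rather than
replacing it.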