# Pagination
Source: https://modelcontextprotocol.io/specification/2026-07-28/server/utilities/pagination

The Model Context Protocol (MCP) supports paginating list operations that may return
large result sets. Pagination allows servers to yield results in smaller chunks rather
than all at once.

Pagination is especially important when connecting to external services over the
internet, but it is also useful for local integrations, where it avoids performance
issues with large data sets.

> [!NOTE]
>
> For brevity, the request examples on this page omit the `_meta` request
> metadata (`io.modelcontextprotocol/protocolVersion`,
> `io.modelcontextprotocol/clientInfo`, and
> `io.modelcontextprotocol/clientCapabilities`). Every request **MUST** include
> the required `_meta` fields; see
> [`_meta`](/specification/2026-07-28/basic/index#_meta).

## Pagination Model

Pagination in MCP uses opaque cursors instead of numbered pages.

* The **cursor** is an opaque string token representing a position in the result set
* **Page size** is determined by the server, and clients **MUST NOT** assume a fixed page
  size
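
A minimal server-side sketch of this model, assuming the position is an offset
serialized as base64-encoded JSON. That encoding and the helper names (`encode_cursor`,
`decode_cursor`, `next_page`) are hypothetical; the protocol does not prescribe a cursor
format.

```python
import base64
import json
from typing import List, Optional, Tuple


def encode_cursor(offset: int) -> str:
    """Pack the server's position into an opaque token."""
    # Assumption: base64-encoded JSON; any string format would work.
    payload = json.dumps({"offset": offset}).encode("utf-8")
    return base64.b64encode(payload).decode("ascii")


def decode_cursor(cursor: str) -> int:
    """Recover the position; only the server interprets the token."""
    return json.loads(base64.b64decode(cursor))["offset"]


def next_page(
    items: List[str], cursor: Optional[str], page_size: int
) -> Tuple[List[str], Optional[str]]:
    """Hypothetical helper: return one page and the cursor for the following page."""
    start = 0 if cursor is None else decode_cursor(cursor)
    end = start + page_size
    next_cursor = encode_cursor(end) if end < len(items) else None
    return items[start:end], next_cursor


items = ["a", "b", "c", "d", "e"]
first, cursor = next_page(items, None, page_size=2)
# The server picks a different page size for the second page.
second, cursor = next_page(items, cursor, page_size=3)
print(first, second, cursor)  # ['a', 'b'] ['c', 'd', 'e'] None
```

Because the token records a position rather than a page number, the server can change
the page size between requests without skipping or repeating items.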

## Response Format

Pagination starts when the server sends a **response** that includes:

* The current page of results
* An optional `nextCursor` field, present when more results exist

```json theme={null}
{
  "jsonrpc": "2.0",
  "id": "123",
  "result": {
    "resultType": "complete",
    "resources": [...],
    "nextCursor": "eyJwYWdlIjogM30=",
    "ttlMs": 300000,
    "cacheScope": "public"
  }
}
```
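
A minimal sketch of how a server might assemble this response, adding `nextCursor` only
when another page exists. The `build_list_response` helper is hypothetical, the resource
entries are placeholders, and the `resultType`, `ttlMs`, and `cacheScope` values are
copied from the example above.

```python
from typing import Any, Dict, List, Optional


def build_list_response(
    request_id: str, resources: List[Any], next_cursor: Optional[str]
) -> Dict[str, Any]:
    """Hypothetical helper: wrap one page of resources in a JSON-RPC response."""
    result: Dict[str, Any] = {
        "resultType": "complete",
        "resources": resources,
        "ttlMs": 300000,
        "cacheScope": "public",
    }
    # Leave the field out entirely on the final page.
    if next_cursor is not None:
        result["nextCursor"] = next_cursor
    return {"jsonrpc": "2.0", "id": request_id, "result": result}


# Placeholder strings stand in for real resource objects.
more = build_list_response("123", ["r1", "r2"], "eyJwYWdlIjogM30=")
last = build_list_response("124", ["r3"], None)
print("nextCursor" in more["result"], "nextCursor" in last["result"])  # True False
```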

## Request Format

After receiving a `nextCursor`, the client can *continue* paginating by sending a request
that passes the value back as `cursor`:

```json theme={null}
{
  "jsonrpc": "2.0",
  "id": "124",
  "method": "resources/list",
  "params": {
    "cursor": "eyJwYWdlIjogM30="
  }
}
```
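
A minimal sketch of the client side, showing that the first request carries no cursor
and later requests echo the token unchanged. The `build_list_request` helper is
hypothetical, and the required `_meta` fields are omitted as in the other request
examples on this page.

```python
from typing import Any, Dict, Optional


def build_list_request(
    request_id: str, method: str, cursor: Optional[str] = None
) -> Dict[str, Any]:
    """Hypothetical helper: build a list request, optionally resuming at a cursor."""
    params: Dict[str, Any] = {}  # Required `_meta` fields omitted for brevity.
    if cursor is not None:
        params["cursor"] = cursor  # Forwarded verbatim, never parsed or modified.
    return {"jsonrpc": "2.0", "id": request_id, "method": method, "params": params}


initial = build_list_request("123", "resources/list")
follow_up = build_list_request("124", "resources/list", "eyJwYWdlIjogM30=")
print(initial["params"])    # {}
print(follow_up["params"])  # {'cursor': 'eyJwYWdlIjogM30='}
```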

## Pagination Flow

```mermaid theme={null}
sequenceDiagram
    participant Client
    participant Server

    Client->>Server: List Request (no cursor)
    loop Pagination Loop
      Server-->>Client: Page of results + nextCursor
      Client->>Server: List Request (with cursor)
    end
    Server-->>Client: Final page of results (no nextCursor)
```
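
This flow can be sketched as a client loop that runs until a result arrives without a
`nextCursor`. The `send_request` function and its canned `PAGES` are hypothetical
stand-ins for a real transport and server, and plain strings stand in for resource
objects.

```python
from typing import Any, Callable, Dict, Iterator

# Hypothetical server results, keyed by the cursor that requests them.
PAGES = {
    None: {"resources": ["a", "b"], "nextCursor": "token-1"},
    "token-1": {"resources": ["c"], "nextCursor": "token-2"},
    "token-2": {"resources": ["d", "e"]},  # Final page: no nextCursor.
}


def send_request(method: str, params: Dict[str, Any]) -> Dict[str, Any]:
    """Hypothetical transport: return the `result` object for a request."""
    return PAGES[params.get("cursor")]


def iter_resources(send: Callable[[str, Dict[str, Any]], Dict[str, Any]]) -> Iterator[Any]:
    """Yield every resource, requesting further pages on demand."""
    params: Dict[str, Any] = {}  # The first request carries no cursor.
    while True:
        result = send("resources/list", params)
        yield from result["resources"]
        cursor = result.get("nextCursor")
        if cursor is None:
            return
        params = {"cursor": cursor}


resources = list(iter_resources(send_request))
print(resources)  # ['a', 'b', 'c', 'd', 'e']
```

The same loop handles a non-paginated server, since a first result without `nextCursor`
ends iteration after one request.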

## Operations Supporting Pagination

The following MCP operations support pagination:

* `resources/list` - List available resources
* `resources/templates/list` - List resource templates
* `prompts/list` - List available prompts
* `tools/list` - List available tools
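
Since these operations share the same cursor mechanism, a client could handle them with
one routine. In this sketch, only the `resources` result field appears on this page; the
`resourceTemplates`, `prompts`, and `tools` field names are assumptions to confirm
against each operation's schema, and `split_page` is a hypothetical helper.

```python
from typing import Any, Dict, List, Optional, Tuple

# Assumption: every field name here except "resources" comes from outside this page.
RESULT_FIELDS = {
    "resources/list": "resources",
    "resources/templates/list": "resourceTemplates",
    "prompts/list": "prompts",
    "tools/list": "tools",
}


def split_page(method: str, result: Dict[str, Any]) -> Tuple[List[Any], Optional[str]]:
    """Hypothetical helper: return a page's items and its next cursor, if any."""
    if method not in RESULT_FIELDS:
        raise ValueError(f"{method} is not a paginated list operation")
    return result[RESULT_FIELDS[method]], result.get("nextCursor")


tools, cursor = split_page("tools/list", {"tools": ["t1"], "nextCursor": "token-1"})
print(tools, cursor)  # ['t1'] token-1
```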

## Implementation Guidelines

1. Servers **SHOULD**:
   * Provide stable cursors
   * Handle invalid cursors gracefully

2. Clients **SHOULD**:
   * Treat a missing `nextCursor` as the end of results
   * Support both paginated and non-paginated flows

3. Clients **MUST** treat cursors as opaque tokens:
   * Don't make assumptions about cursor format
   * Don't attempt to parse or modify cursors
   * Don't infer anything from a cursor value other than whether a non-null value
     was provided (e.g., an empty string is a valid cursor and thus **MUST NOT**
     be treated as the end of results)
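
A minimal sketch of two of these guidelines. It assumes one reading of "stable": a cursor
keeps pointing at the same position when items are added between requests, achieved here
with keyset pagination over unique, sorted names. The `list_page` and `has_more` helpers
and the `items` field are hypothetical.

```python
import bisect
from typing import Any, Dict, List, Optional


def list_page(names: List[str], cursor: Optional[str], page_size: int = 2) -> Dict[str, Any]:
    """Hypothetical server helper using keyset pagination over unique names."""
    ordered = sorted(names)
    # Assumption: the cursor is the last name returned, so resume just after it.
    start = 0 if cursor is None else bisect.bisect_right(ordered, cursor)
    page = ordered[start:start + page_size]
    result: Dict[str, Any] = {"items": page}
    if start + page_size < len(ordered):
        result["nextCursor"] = page[-1]
    return result


def has_more(result: Dict[str, Any]) -> bool:
    """Hypothetical client helper: test for presence, not truthiness."""
    # A truthiness check would wrongly stop on an empty-string cursor.
    return result.get("nextCursor") is not None


names = ["b", "c", "d", "e"]
first = list_page(names, None)
names.append("a")  # A new item sorts before the cursor position.
second = list_page(names, first["nextCursor"])
print(first["items"], second["items"])             # ['b', 'c'] ['d', 'e']
print(has_more({"nextCursor": ""}), has_more({}))  # True False
```

An offset-based cursor would have returned `c` a second time after the insertion, while
the keyset cursor resumes at `d`.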

## Error Handling

Invalid cursors **SHOULD** result in an error with code `-32602` (Invalid params).
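
A minimal sketch of a server rejecting a cursor it cannot interpret. The
base64-encoded offset format, the page size, the error message text, and the
`parse_cursor` and `handle_list` helpers are assumptions; the error code comes from the
rule above.

```python
import base64
import json
from typing import Any, Dict, List

INVALID_PARAMS = -32602
PAGE_SIZE = 2  # Assumption: an arbitrary server-chosen page size.


def parse_cursor(cursor: str, total: int) -> int:
    """Hypothetical helper: decode an offset cursor or raise ValueError."""
    try:
        offset = json.loads(base64.b64decode(cursor, validate=True))["offset"]
    except (ValueError, KeyError, TypeError) as exc:
        # Covers bad base64, bad JSON, a missing key, and unexpected types.
        raise ValueError("malformed cursor") from exc
    if type(offset) is not int or not 0 <= offset <= total:
        raise ValueError("cursor out of range")
    return offset


def handle_list(request: Dict[str, Any], resources: List[Any]) -> Dict[str, Any]:
    """Hypothetical handler: return one page or an Invalid params error."""
    cursor = request.get("params", {}).get("cursor")
    try:
        start = 0 if cursor is None else parse_cursor(cursor, len(resources))
    except ValueError:
        error = {"code": INVALID_PARAMS, "message": "Invalid cursor"}
        return {"jsonrpc": "2.0", "id": request["id"], "error": error}

    end = start + PAGE_SIZE
    result: Dict[str, Any] = {
        "resultType": "complete",
        "resources": resources[start:end],
        "ttlMs": 300000,
        "cacheScope": "public",
    }
    if end < len(resources):
        token = json.dumps({"offset": end}).encode("utf-8")
        result["nextCursor"] = base64.b64encode(token).decode("ascii")
    return {"jsonrpc": "2.0", "id": request["id"], "result": result}


request = {
    "jsonrpc": "2.0",
    "id": "125",
    "method": "resources/list",
    "params": {"cursor": "not-a-cursor"},
}
response = handle_list(request, ["a", "b", "c"])
print(response["error"]["code"])  # -32602
```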